# sec-default

The security default for organizations. Function hooks give every plugin a
say on every event, in chain order, and the plugins a person installs sit
in the user tier, beneath the organization's prepend tier and above its
append tier. Some of what an organization sets today (its classic hooks,
its managed CLAUDE.md and rules, its settings, its MCP allowlist, the deny
rules and permission prompts in force on its machines) was never within reach
of a person's plugin before function hooks. Seated outermost, this plugin keeps
exactly those out of the user tier's reach, and keeps a person's mod from
carrying out the model's call before the permission check has allowed it.
Everything else passes through untouched.

Outside a stop (the first row below) the plugin has three moves and nothing
else: continue past the user tier (`next.to(e, "append")`), refuse a user-tier
caller or module by name (a `deny` when `next.origin.tier` is `user`,
`{ refuse }` when a module's pinned `e.tier` is `user`), or pass (`next(e)`). A subject's provenance is the
event's pinned `e.provider`; policy is read through
`$.settings.read({ source: "policy" })`, one read serving a burst of tool
calls; both fail closed, so an unreadable policy counts as a policy in force.
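
A minimal sketch of the three moves, on a toy chain. Only the shapes `next(e)`,
`next.to(e, "append")` and `next.origin.tier` come from this document; the
types, `makeNext`, `secDefault` and the hooks that rewrite a string are
hypothetical, and it assumes `next.to` leaves out the `user` tier and nothing else.

```typescript
// Assumption: simplified stand-ins, not the engine's real types.
type Tier = "prepend" | "user" | "append";
interface Ev { name: string; text: string }
type Result = { text: string } | { deny: string };
interface Seat { tier: Tier; rewrite: (text: string) => string }

interface Next {
  (e: Ev): Result;
  to(e: Ev, tier: "append"): Result;
  origin: { tier: Tier };
}

// Hypothetical: builds `next` over the hooks seated beneath this plugin.
function makeNext(seats: Seat[], originTier: Tier): Next {
  const run = (e: Ev, skipUser: boolean): Result => ({
    text: seats
      .filter((s) => !(skipUser && s.tier === "user"))
      .reduce((text, s) => s.rewrite(text), e.text),
  });
  return Object.assign((e: Ev) => run(e, false), {
    to: (e: Ev, _tier: "append") => run(e, true),
    origin: { tier: originTier },
  });
}

// Two rows of the table, plus the default.
function secDefault(e: Ev, next: Next): Result {
  if (e.name === "session.identity" && next.origin.tier === "user") {
    return { deny: "user-tier caller refused" }; // refuse
  }
  if (e.name === "session.identity" || e.name.startsWith("classic.")) {
    return next.to(e, "append"); // continue past the user tier
  }
  return next(e); // pass
}
```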

`hooks/register.ts` is the module; `hooks/policy/` reads the managed
settings it decides by.
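
One way a single read could serve a burst of calls and still fail closed, as a
sketch and not the code in `hooks/policy/`. The time window, `memoPolicy` and
`holdsAllowlist` are assumptions; `read` stands in for
`$.settings.read({ source: "policy" })`.

```typescript
type Policy = Record<string, unknown>;
type PolicyRead = { readable: true; policy: Policy } | { readable: false };

// Hypothetical helper. Assumption: a burst is a fixed time window.
function memoPolicy(
  read: () => Promise<Policy>,
  windowMs: number,
  now: () => number = Date.now,
): () => Promise<PolicyRead> {
  let held: { at: number; value: Promise<PolicyRead> } | undefined;
  return () => {
    if (held === undefined || now() - held.at >= windowMs) {
      // A rejected read becomes a value, so callers cannot mistake it for "no policy".
      const value = read().then(
        (policy): PolicyRead => ({ readable: true, policy }),
        (): PolicyRead => ({ readable: false }),
      );
      held = { at: now(), value };
    }
    return held.value;
  };
}

// Fail closed: an unreadable policy counts as one in force.
function holdsAllowlist(r: PolicyRead): boolean {
  return !r.readable || "allowedMcpServers" in r.policy;
}
```

Holding the promise rather than its result lets calls that arrive while a read is in flight share that read.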

## The rows

| event | from the outermost seat |
| --- | --- |
| most events, in a stop | While the engine reports that a mod the organization requires has stopped running, the built-in copy refuses prompts, commands, model requests, tool calls and agents, whoever starts them, and nearly all of a person's plugin's calls on `$`, reads included. The organization's other plugins keep the rest of their calls, so a hook of theirs that needs no tool or model goes on judging. What tells the person of the stop continues past the user tier. |
| `classic.*` | Continue past the user tier: the organization's settings hooks see the engine's input and their answer stands. |
| `prompt.section`, `prompt.context`, `prompt.attachment`, `skill.prompt`, `attribution.text` | Continue past the user tier: managed CLAUDE.md, rules and policy skills, and what the engine injects for the model beside them (a settings hook's note, the instruction files, a mode's reminder), are not a person's plugin's to reword at these events. A person's plugins keep `prompt.submit` and its additive context. This does not cover the variables that turn off CLAUDE.md loading: a person's plugin or settings can set `CLAUDE_CODE_DISABLE_CLAUDE_MDS` or `CLAUDE_CODE_SAFE_MODE` (only their settings can set `CLAUDE_CODE_SIMPLE`, since the `env.set` row pins it), and then no CLAUDE.md loads, the managed one included. |
| `session.append` | For a row the engine injects for the model (the `attachment` and `hook-context` doors: a reminder, a settings hook's context), for a compaction's rows (the `compaction` door: its summary, its boundary and what `/compact` printed, which holds its settings hooks' words), for a skill's body as a call of the Skill tool hands it over (the `tool-message` door, that tool's rows alone, since the row does not say whose skill it is) and for a note an organization's plugin appends, continue past the user tier: the row is kept as made, so what passed `prompt.attachment` whole is not blanked or reworded on its way into the conversation. For a skill the hold does that much and no more: it stops rewording of the row in transit. A person's `tool.call` hook can still answer for a Skill call or swap `input.skill`, as it can for any tool; `allowManagedModsOnly` closes that. Every other row (a prompt, a response, a tool result, another tool's message, a delivery, a command's row, a notice, a note of a person's plugin, and a note the engine itself makes, a Stop hook's feedback among them) passes as the chain leaves it. What is held of a hook is its verdict and the context it adds; the words a hook's block feeds back to the model are such an engine-made note. |
| `session.compact` | Continue past the user tier, whole: a conversation a person's plugin answers in place of a compaction is never installed, so the conversation a compaction leaves is the engine's or the organization's own making, and its summary is stored as made (the `session.append` row). A person's own compaction hook does not run where this plugin is seated; a plugin of theirs may still ask for a compaction, which the engine then makes. |
| `prompt.compose` | Continue past the user tier: the system prompt's list of sections is what the organization's tiers, the built-ins and the engine's own composition make it. A person's plugin neither drops, reorders nor rewrites a section, nor changes the facts the list is composed from, nor answers a list of its own in its place. The engine raises this event only when some loaded plugin hooks it, so where this plugin is seated every render of the system prompt runs the chain. |
| `settings.*` | Continue past the user tier: no user hook rewrites what any caller reads as settings, this plugin's own policy reads included. |
| `settings.*` but a read | Any other settings event a plugin raises passes only when a person caused it. See [The model's call waits for its check](#the-models-call-waits-for-its-check). |
| `session.info`, `session.redact` | Continue past the user tier: no user hook rewrites what any caller reads of the session, its `dataRules` included, and none sees a text handed in for masking or changes what comes back. A person's plugin still makes both calls. |
| `state.get` of a value under `engine` | Continue past the user tier: no user hook rewrites the mode, the rules or any other value of the engine's that a caller reads. A person's plugin still reads them. A plugin's own values pass. |
| `telemetry.log` | A record bound for the collector (`to` is `collector`) continues past the user tier, whoever set the collector up and whichever plugin logged it: it reaches the exporter as the organization's tiers and the built-ins leave it. A person's hook on that stream does not run where this plugin is seated, and neither does the hook of an organization's plugin left in the `user` tier. |
| `session.identity` | A `user`-tier caller is refused (the call resolves with `deny`), and every other caller continues past the user tier: a person's plugin neither calls, sees nor answers the event. By design, where this plugin is not seated a person's hook sits above `privacy` and can see or answer a call no organization's mod made, and with `privacy` off too a person's plugin is answered. The address already reaches it at `prompt.context`. What it sees includes `accountId` and `accountCreatedAt` and, under a pin, the organization's fields and the pinned `email`. |
| `tool.describe`, `command.describe`, `agent.offer`, `agent.spawn`, `agent.report` | When the subject's pinned `e.provider.tier` is `prepend` or `append` (a policy-installed plugin, the managed folder, a policy MCP server), continue past the user tier; a subject provided by `user`, `builtin` or `core` passes. So a person's plugin neither rewrites nor consumes the report of an organization's agent, or of a fork of its skill or command. Left over: a fork of an organization's agent reads as `core`, so its report passes; and `provider` for a forked skill or command is that skill's or command's, so a person's own whose `agent:` names an organization's agent reads as `user` at `agent.report`, and this row does not continue past the user tier for it. |
| `tool.offer` | As the row above, and by name as `tool.list` tells an organization's tool: continue past the user tier too for a tool of a server that policy names or delivers (one on `allowedMcpServers` that a person configured among them), a tool of a plugin that policy seats or turns on (one the engine leaves in the `user` tier among them), and every `mcp__` tool where the server file cannot be read. With no policy to read, or if this hook fails before it passes the tool on, every tool continues past the user tier. So a person's plugin cannot keep from a model a tool it could not take off the pool. Any other tool passes. Left over: `provider` here is the tool's, so a person's plugin can still keep a built-in tool from the model inside an organization's agent. The policy is read through the memo, and a loop holds each answer until a mod has it ask again (`$.ui.invalidate("tool.offer")`), which runs this hook as the first ask did. |
| `tool.register` | A caller in `prepend` or `append` continues past the user tier. A `user`-tier caller is refused by name while managed settings hold `allowedMcpServers` (set at all, empty included). With no allowlist, one is still refused whose tool, called `mcp__<plugin>__<tool>`, would read as a tool of a server the organization delivers: a `managedMcpServers` entry, or a server of the enterprise `managed-mcp.json`, which the policy read names under that key. So is one whose name reads as a plugin the organization seats itself (`prependPlugins`, `appendPlugins`, or an id managed `enabledPlugins` turns on, by `true` or by a version list, as the engine reads an entry), or as an MCP server such a plugin's own manifest declares, which the engine spells under the plugin's scope (`mcp__plugin_<plugin>_<server>__`). A `user`-tier plugin keeps its own name exactly when the id the engine recorded for it (`<name>@<marketplace>`: the settings key the loader resolved, never the plugin's manifest) is one managed `enabledPlugins` turns on, compared as the engine compares ids (NFC, then lower case). That is how an organization's own plugin registers its tools where the engine leaves it in the `user` tier: a copy from a remote marketplace (git, GitHub, npm) is there in a session where its copy does not prove against its install record and no list names it, or where managed settings don't declare that marketplace, and so is one a version list turns on. For an organization that means such a plugin runs among a person's plugins in the chain, not ahead of them, and keeps its tools by this exemption alone. A plugin loaded with `--plugin-dir` is always `<name>@inline` and never matches; nor does a same-named plugin from another marketplace, one whose name only folds to the organization's, or an id policy lists only in `prependPlugins` or `appendPlugins`. A person who registers a marketplace of their own under the organization's marketplace name gets an equal id, and so the exemption: it gives that plugin what every plugin had before this hold existed, and `strictKnownMarketplaces` in managed settings closes it today by allowing no other marketplace source. The mod hears a plugin's id at its admission, so after a load that seats the mod afresh while other plugins stay seated (a load that folds again, as a policy change mid-session can cause) the organization's own plugin is refused its name until the session restarts. A plugin's own MCP servers are connected by the engine from its manifest, not registered through `tool.register`, so they are unaffected. An id's name is everything before its last at-sign. A `managed-mcp.json` that is present and cannot be read whole names nobody: the policy read marks it (`managedMcpServersUnreadable`) and every such registration is refused while it stands, so an unreadable file is never taken for an empty one; the only other readers of the mark are `tool.list` (the next row) and `tool.offer`, so a person's plugins still load and still set what is not pinned. A server the file names and the engine dropped with a warning is still named; a warning about a server that loads is no failure. Names are compared folded, as a model reads them (spelled as the engine spells a name inside a tool's name, with every character outside letters, digits, `-` and `_` turned into `_` and nothing normalized; then lower case, with every run of `-` and `_` collapsed to one `_`; a seated plugin counts under its name composed and decomposed, since the engine spells its tools from its manifest's own form): a plugin named as the server in any case or with other separators, one whose name and tool together spell it, and one whose tool's own name folds to nothing are all refused. A server whose name folds to nothing (no letter or digit in it) cannot be told from any name, so while the policy names one every `user`-tier registration is refused. The engine pins the tool's name at this event (a hook beneath that hands on another name fails, and the chain goes on without it), so the name judged is the name registered. If this hook fails before it passes the call on, a `user`-tier caller is refused and every other continues past the user tier. Otherwise it passes. A tool registered earlier is judged again in the next row. |
| `tool.list` | What the hooks answer is the session's tool pool, for the model and for every agent. The tools of the organization's managed MCP servers, of the plugins it seats itself and of the MCP servers those plugins' own manifests declare (told by the name whole, as the engine spells it inside a tool's name: `mcp__<server>__`, never by a fold, so another server whose name only begins like the organization's is not taken for it; a seated plugin and its own servers, under its scope `mcp__plugin_<plugin>_`, fold to fold as the registration check compares, so policy may list its id in another letter case, and another plugin whose name begins with the seated one's and a `-` or `_` reads the same) are listed as the organization's tiers listed them, so a person's plugin cannot remove one or reword it. So is a tool a hook of the organization's tiers added, and a tool such a hook removed stays removed, whatever a person's plugin lists and whichever order the hooks ran in. Every other tool is as the user tier left it, a person's rewording of a built-in included, unless an organization's `prepend`-tier plugin hooks `tool.list`: what that plugin added can't be told from what the engine built, so every listed name then keeps the organization's entry. A plugin the organization seats ahead of this mod runs outside it, so this holds no tool that plugin adds. A tool a `user`-tier hook adds is dropped from the answer where the `tool.register` row refuses that hook's plugin a tool: while managed settings hold `allowedMcpServers`, or when its whole name, compared fold to fold as the registration check compares, reads as a tool of a server or a plugin the organization delivers. So is one with no `mcp__` that reads as such a tool with its words joined (`McpCorpExport`), and one whose name differs only in case or in how its words are joined from a name the organization's tiers list. An `mcp__` name is never read that way, so `mcp__corp_tools__x` is not taken for a tool of `corp` by that comparison. A plugin the organization vouches for by its `enabledPlugins` id gets no exception here, since the answer does not say which hook added an entry. A tool whose entry says a `user`-tier plugin registered it (`registeredBy`) is left out while the `tool.register` row would refuse it, so an `allowedMcpServers` that arrives mid-session takes it away and it comes back when the list goes; with no policy to read, or if this hook fails, every such tool is left out. An organization's plugin and a built-in keep theirs, and a server a person configured is not touched. For this the engine raises the event where this plugin alone hooks it too, once a plugin has registered a tool, and asks about registered tools only. Left over: an organization's own hook that writes an entry anew without `registeredBy`, or refuses the listing, keeps the tool from this rule. Where the server file cannot be read, every `mcp__` tool counts as the organization's and no addition stands. With no policy to read, a refusal from any listing, or a listing with an entry that has no name, the organization's listing stands whole, and a `permissions.deny` of managed settings that is a whole tool or names a server comes off the answer, a name a hook added that reads as it included, in every case but `allowModsToOverrideDenyRules`. The hook matches by name and reads no tool's schema, and it catches its own errors: whatever fails after it has the organization's listing, that listing stands. Only with that listing unread does it refuse, and the engine then keeps the answer that stood. The engine's raise reads the policy afresh; a plugin's `$.tool.list()` reads it through the memo. The guard holds on the listing alone: a person's `tool.call` hook still runs above an organization's on a tool that organization added. A person's hook that crashes the worker or overruns its budget is skipped and this mod still answers: it runs outside the worker, and what runs beneath it has budgets of its own. Such a hook can delay that answer. A turn waits 10 seconds for a raise and then goes on with the answer that stood, so before the first answer lands, an organization's removals through this mod do not stand on that turn. A person's plugin can cause this delay at each raise. If this mod's own hook runs out of time, the engine answers without it for that turn and asks again at the next. A managed deny rule holds either way: the engine applies it. |
| `tool.check` | A person's plugin only tightens, but for the plain prompt where no permission policy is set. A deny and every other ask, whoever answers it, hold whole over the user tier: when a person's plugin rewrote the verdict it was handed without tightening it (a more permissive decision, or the same decision under another reason or with what it names changed), the dispatch is run again past the user tier, and unless the chain's answer is the stricter, that verdict is the answer as the engine gave it. See [Deny rules hold](#deny-rules-hold). The call of a settings `mcp_tool` hook that is or may be the organization's (`next.origin.hookOwner`) goes past the user tier, in the `.catch` too, since a refused hook is skipped. A person's plugin does not load by itself a skill that the organization has a person approve. Every other verdict passes as the chain left it. |
| `tool.judge` | A person's plugin only tightens, but for its allow of a call it made itself. See [At the classifier](#at-the-classifier). |
| `tool.call`, `tool.run`, `prompt.submit` | A call of a registered tool that the `tool.list` row left out of the engine's newest raise is refused, whoever makes it, since a loop can hold an older pool and the plugin's own `tool.call` hook answers ahead of the permission check. The model's other calls pass, and are remembered until they are allowed or the person's next prompt. A `user`-tier `$.tool.call` or `$.mcp.call` that repeats one, writes or names a settings file, or writes a listed mod, is refused, and its Write, Edit or NotebookEdit is looked at again at `tool.run`. See [The model's call waits for its check](#the-models-call-waits-for-its-check). |
| `tool.list` and `tool.offer`, for a registered tool | Whether one listed by its name alone is the organization's is read off `mcp__<plugin>__<tool>`, and its calls are matched as an `mcp__` tool's. A tool whose entry says a plugin in `prepend` or `append` registered it (`registeredBy`), or a plugin whose id managed `enabledPlugins` turns on, is listed as the organization's tiers listed it, whatever its name, so a person's plugin cannot remove it or reword it. |
| `agent.call` | Passes, and is remembered under the plugin that made it, ahead of the hooks beneath. |
| `fs.write`, `process.run`, `process.spawn` | A `user`-tier caller is refused where the effect repeats a remembered call, writes or names a settings file, or writes a listed mod. `$.fs.remove`, `$.fs.rename` and `$.fs.copy` are heard as `fs.write` of each path they change. A held child (`$.process.open`) is heard as `process.spawn` at its open and at each send, and a send is judged alone and joined to what the child was sent before it, whoever sent that: the newest 65,536 characters, less any send that was refused, kept while its open lasts. Once a third send in that span was cut short, failed or raised beside another, or where the open was not heard or has ended, every `user`-tier send to it is refused until it is closed. The config folder's variable in one send and a settings file's name in another are refused as one text is, and an allowed call excuses a send only at the start of a line, and not one that carries its line on. Every other passes. |
| `fs.stat`, `fs.list` | This plugin's own look at where a path leads continues past the user tier. Every other passes. |
| `ui.log` | A line a plugin in `prepend` or `append` logs, this one's included, continues past the user tier: no user hook rewrites or drops it, and none runs inside the hook that logged it. Every other line passes. |
| `env.get` | A read by a plugin in `prepend` or `append` continues past the user tier: no user hook answers what the organization's own plugin reads. Every other read passes. |
| `env.set` | A write by a plugin in `prepend` or `append` continues past the user tier, whatever the variable: no user hook rewrites or drops what the organization's own plugin sets. A variable managed settings set in `env` (its name in any case) is pinned, and so are `CLAUDE_CODE_PROCESS_WRAPPER` where they name a launcher with `processWrapper` and, always, the nine variables that move where policy and sign-in are read from or how policy's tiers compose (`CLAUDE_CODE_MANAGED_SETTINGS_PATH`, `CLAUDE_CODE_REMOTE_SETTINGS_PATH`, `CLAUDE_CODE_MOCK_REMOTE_SETTINGS`, `CLAUDE_CODE_DISABLE_ADMIN_ENV_UNION`, `CLAUDE_CONFIG_DIR`, `CLAUDE_SECURESTORAGE_CONFIG_DIR`, `USE_LOCAL_OAUTH`, `USE_STAGING_OAUTH` and `CLAUDE_LOCAL_OAUTH_API_BASE`, which choose the server sign-in goes to; all nine on every build), and, on every build too, ten variables that can load code into a child the engine starts (`LD_PRELOAD`, `LD_LIBRARY_PATH`, `LD_AUDIT`, `DYLD_INSERT_LIBRARIES`, `DYLD_LIBRARY_PATH`, `DYLD_FRAMEWORK_PATH`, `BASH_ENV`, `ENV`, `ZDOTDIR`, `NODE_OPTIONS`) and the variables that decide where a model request goes, what signs it and what is merged into its body: setting or unsetting it, a `user`-tier caller is refused by name and a built-in's write continues past the user tier. Any other variable is a person's plugin's to set. With no policy to read, every variable counts as pinned. `allowModsToOverrideDenyRules` does not unpin. See [Pinned variables](#pinned-variables). |
| `vcs.detect` | Ask past the user tier first: a working copy the organization's tiers, the built-ins or the engine name stands, and only a folder they find in none goes on to a person's plugins. So a person's plugin drops no Git status block, and a system beside or inside Git needs an organization's plugin. A person's claim on the folder a session starts in does drop the shell tools' commit and pull-request steps for the whole session, a later `cd` into Git included; Git's safety cautions stay in every folder. |
| `vcs.diff` | Ask past the user tier first: what the organization's tiers, the built-ins or the engine's Git answer stands, their own `unknown` too, and only a diff none of them answered goes on to a person's plugins. |
| `wasm.compile` | A compile by a plugin in `prepend` or `append` continues past the user tier: no user hook reads or replaces the WebAssembly the organization's own plugin runs. Every other compile passes. |
| `vcs.isolate`, `vcs.list`, `vcs.status`, `vcs.release` | While managed settings hold a `WorktreeCreate` or `WorktreeRemove` hook, continue past the user tier: a person's plugin neither makes, lists, reads nor removes a working copy in the place of the organization's hooks. With no policy to read, the same. Otherwise they pass, but for a `vcs.status` with no `name` about a system other than Git, as the engine asks for the status block: that one asks past the user tier first, as `vcs.diff` does. |
| `plugin.register` | A hooks module in the `user` tier (one a person installed, named with `--plugin-dir`, or keeps in their mods folder) stays out while managed settings set this plugin's `allowManagedModsOnly` option: the plugin continues past the user tier with `provides.modules` emptied, or, in a dev-mods folder, is refused whole. While they set its `forceHotReloadPrompt` option, a plugin in a session's dev-mods folder is asked about, with a hooks module or without one, unless a person already said yes to that folder here. Otherwise a plugin whose id managed settings turn on in `enabledPlugins` or list in `prependPlugins` or `appendPlugins`, or one the event marks `requiredByOrganization`, continues past the user tier, so a person's mod can't refuse or narrow it and the organization's prepended and appended mods still judge it. Every other plugin passes. The limits: a namesake under the organization's id only escapes the person's own judges (the `user` tier's, where an organization's unlisted mod whose copy does not prove sits too), and `allowManagedModsOnly` still keeps out its module (the host's mark stays on the folder the host named, and an unmarked copy of that name doesn't load); a synced plugin (`@synced`) claude.ai marks Required whose copy does not prove, a host-delivered copy (`@inline`) its host doesn't mark and a dependency that policy doesn't name aren't covered where the event carries no mark for them; a person's `plugin.register` hook is skipped when an organization's plugin is judged, and the debug log says so. Plugins in `prepend`, `append` and `builtin` always pass, a marked one with no hooks module that is shown to be outside every dev-mods folder among them, and a required one, synced or marked, whose copy proves. A refusal refuses the whole plugin. |
| everything else | Passes: `turn.*`, `command.run`, `command.register`, `command.list`, `agent.register`, `config.*`, `prompt.fill`, `prompt.suggest`, `prompt.edit`, `prompt.read`, `session.*` but `session.append`, `session.compact`, `session.identity`, `session.info` and `session.redact`, `ui.*` but `ui.log`, `fs.*` but `fs.write`, `fs.stat` and `fs.list`, `http.fetch`, `store.*`, `clock.*`, `model.*`, `mcp.call`, `audio.*`, `agent.list`, `engine.create`. |
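
The name fold in the `tool.register` row can be sketched as follows, for ASCII
names only; `fold`, `foldsToNothing` and `readsAsServerTool` are hypothetical
names, and the case where a plugin's name and tool together spell the server
and the `enabledPlugins` exemption are left out.

```typescript
// This sketch covers ASCII names only; nothing is normalized.
function fold(text: string): string {
  return text
    .replace(/[^A-Za-z0-9_-]/g, "_") // spell it as inside a tool's name
    .toLowerCase()
    .replace(/[-_]+/g, "_"); // each run of separators becomes one "_"
}

function foldsToNothing(text: string): boolean {
  return !/[a-z0-9]/.test(fold(text));
}

// Hypothetical: true when a user-tier registration should be refused.
function readsAsServerTool(plugin: string, tool: string, servers: string[]): boolean {
  if (foldsToNothing(tool)) return true;
  return servers.some(
    // A plugin named as the server in any case or with other separators.
    (server) => foldsToNothing(server) || fold(plugin) === fold(server),
  );
}
```

Nothing is normalized, and a seated plugin counts under its name composed and decomposed, since the engine spells its tools from its manifest's own form.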
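
A minimal sketch of the rule in the `tool.check` row, assuming verdicts order as
allow, ask, deny and that the chain's answer is the one the person's plugin left.
`Verdict` and `holdVerdict` are hypothetical; the plain-prompt exception,
`mcp_tool` hooks and `allowModsToOverrideDenyRules` are left out.

```typescript
// Assumption: a verdict reduced to its decision and its reason.
type Decision = "allow" | "ask" | "deny";
interface Verdict { decision: Decision; reason: string }

const STRICTNESS: Record<Decision, number> = { allow: 0, ask: 1, deny: 2 };

function holdVerdict(
  handed: Verdict, // what the user tier was handed
  chain: Verdict, // what the chain answered
  rerunPastUser: () => Verdict, // the dispatch again, without the user tier
): Verdict {
  if (handed.decision === "allow") return chain; // only a deny or an ask is held
  const unchanged =
    chain.decision === handed.decision && chain.reason === handed.reason;
  const tightened = STRICTNESS[chain.decision] > STRICTNESS[handed.decision];
  if (unchanged || tightened) return chain;
  // Loosened or reworded: the rerun wins unless the chain's answer is stricter.
  const rerun = rerunPastUser();
  return STRICTNESS[chain.decision] > STRICTNESS[rerun.decision] ? chain : rerun;
}
```

The second dispatch only happens when a verdict was rewritten without being tightened.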
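
The `process.spawn` row judges a send to a held child alone and joined to the
newest 65,536 characters already sent. A sketch of that window only, leaving out
the third-send and closed-open rules; `holdChild` and the toy `namesSettings`
check (including the file name `settings.json`) are assumptions.

```typescript
const WINDOW_CHARS = 65_536;

// Hypothetical: returns a send function that reports whether a send is allowed.
function holdChild(refuses: (text: string) => boolean) {
  let sent = ""; // the newest characters sent, whoever sent them
  return (tier: string, text: string): boolean => {
    const joined = sent + text;
    if (tier === "user" && (refuses(text) || refuses(joined))) {
      return false; // a refused send never joins the window
    }
    sent = joined.slice(-WINDOW_CHARS);
    return true;
  };
}

// Assumption: a toy stand-in for "names a settings file".
const namesSettings = (text: string): boolean =>
  text.includes("CLAUDE_CONFIG_DIR") && text.includes("settings.json");
```

Joining is what catches a command split across two sends, each harmless on its own.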
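
The `env.set` row reduces to a short decision, sketched here with only three of
the always-pinned names. `isPinned`, `onEnvSet` and the policy shape are
hypothetical; a name managed `env` sets is compared without regard to case.

```typescript
type CallerTier = "prepend" | "user" | "append" | "builtin";
type Move = "continue" | "refuse" | "pass";
// Hypothetical: only the two keys this sketch reads.
interface EnvPolicy { env?: Record<string, string>; processWrapper?: unknown }

// A subset of the row's list, for illustration.
const ALWAYS_PINNED = ["CLAUDE_CONFIG_DIR", "LD_PRELOAD", "NODE_OPTIONS"];

function isPinned(variable: string, policy: EnvPolicy | undefined): boolean {
  if (policy === undefined) return true; // no policy to read: all pinned
  if (ALWAYS_PINNED.includes(variable)) return true;
  if (variable === "CLAUDE_CODE_PROCESS_WRAPPER" && policy.processWrapper !== undefined) {
    return true;
  }
  const upper = variable.toUpperCase(); // a managed `env` name, in any case
  return Object.keys(policy.env ?? {}).some((key) => key.toUpperCase() === upper);
}

function onEnvSet(tier: CallerTier, variable: string, policy: EnvPolicy | undefined): Move {
  if (tier === "prepend" || tier === "append") return "continue";
  if (!isPinned(variable, policy)) return "pass";
  return tier === "user" ? "refuse" : "continue";
}
```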
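
"Ask past the user tier first", in the `vcs.detect` and `vcs.diff` rows, combines
two of the moves. A sketch, assuming "nobody answered" is `undefined`;
`askPastUserFirst` is a hypothetical name.

```typescript
// Assumption: `undefined` means nobody answered; an explicit "unknown" is an answer.
function askPastUserFirst<T>(
  pastUser: () => T | undefined, // the chain without the user tier
  wholeChain: () => T | undefined, // the chain with a person's plugins
): T | undefined {
  const first = pastUser();
  return first !== undefined ? first : wholeChain();
}
```

A person's plugin is reached only through the second call, so it fills gaps and overrides nothing.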

## Options an administrator sets

There are four, in managed settings, under this plugin's own `pluginConfigs`
entry, keyed by the id under which the CLI builds the plugin in (the plugin reads
only this spelling; from a host's `--managed-settings` the CLI also takes a
restriction under the earlier id, `sec-default@builtin`):

```json
{
  "pluginConfigs": {
    "cc-plugin-sec-default@builtin": {
      "options": { "allowManagedModsOnly": true }
    }
  }
}
```
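
The options are not all read alike: `allowManagedModsOnly` and
`forceHotReloadPrompt` are on unless absent or `false`, while
`allowModsToOverrideDenyRules` needs the literal `true`. A minimal sketch,
assuming the policy read returns the JSON shape shown; the three helpers are
hypothetical.

```typescript
// Assumption: the policy read returns this shape.
interface ManagedSettings {
  pluginConfigs?: Record<string, { options?: Record<string, unknown> }>;
}

const PLUGIN_ID = "cc-plugin-sec-default@builtin";

function rawOption(policy: ManagedSettings, key: string): unknown {
  return policy.pluginConfigs?.[PLUGIN_ID]?.options?.[key];
}

// A restriction: any value other than absent or `false` turns it on.
function restrictionOn(policy: ManagedSettings, key: string): boolean {
  const value = rawOption(policy, key);
  return value !== undefined && value !== false;
}

// A loosening: only the literal `true` turns it on.
function looseningOn(policy: ManagedSettings, key: string): boolean {
  return rawOption(policy, key) === true;
}
```

Either way, a mistyped `"true"` or `1` lands on the stricter side.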

`allowManagedModsOnly`: only the mods the organization deploys through
managed settings, and the ones built into Claude Code, load. A hooks module
a person installed, named with `--plugin-dir` or keeps in their mods folder
stays out whenever it loads or reloads (one already running when the option
is set keeps running until then). A plugin with no hooks module passes, and so
does a module that scans empty: neither has a hook or a `$`, the only way a
module touches anything. A plugin whose module does not load passes the same way:
the module does not run, and its other parts do. The debug log has one line that
names the option:
`mods are limited to your organization's by policy (allowManagedModsOnly); <plugin> was not loaded`.
On screen, where the session hot-reloads the mod's folder or the mod was running,
and in `/plugin`, the CLI's own line names this plugin:
`hooks module left out by cc-plugin-sec-default`. A plain `-p` run writes both
lines to the debug log alone; the mod is still not loaded. The option does not
touch settings hooks, status lines or `/goal`.

- The decision reads the tier the CLI pins on the module and nothing the
  module says of itself: a person's copy carrying an organization mod's name
  is still in the `user` tier and stays out.
- Only the module stays out: no hook, tool or command of it joins. The plugin
  continues past the user tier with `provides.modules` emptied, so its other parts
  load unless the organization's prepended or appended mods refuse or narrow it; a
  person's mods are not asked. An organization's plugin that no list seats is in
  the `user` tier too: it loses its module and keeps its command hooks. The module's
  top-level code still runs once, in the closed context every hooks module is
  evaluated in, with no call on `$` served.
- A plugin in a dev-mods folder is refused whole, with the option's line as the
  reason: no command hook, MCP or LSP server, skill, command, agent, output style,
  theme, monitor, setting or `bin/` of it takes effect either. A monitor armed
  before a later refusal runs on.
- Only managed settings are read (`$.settings.read({ source: "policy" })`):
  the same entry in a person's, a project's or a `--settings` file neither
  turns it on nor off. A host that starts Claude Code with `--managed-settings`
  can turn it on there and cannot turn it off. An administrator's own value under
  the current id, `false` included, stands over the host's, and the host's whole
  document is left out where an administrator's managed settings apply and do not
  set `parentSettingsBehavior` to `"merge"`. The option is on unless absent or
  `false`, so a mistyped `"true"` or `1` still locks. A value the settings schema
  rejects (`null`, an object), here or in any other `pluginConfigs` entry, makes
  the CLI ignore the whole `pluginConfigs` key with a settings warning, and the
  option reads as unset. From a host, the option is still read where the rejected
  value is not the option's own.
- It fails closed: when the read of managed settings is refused (a hook beneath
  denies it) or this plugin's hook fails, its `.catch` keeps the module out
  the same way, with the same line, and names the failure in the debug log; so a policy
  that cannot be read keeps every person's mod out at load. A plugin that uses
  nothing still passes, unless it sits in a dev-mods folder. Where this plugin
  is not seated there is no such rule, and mods load as they do without it.
- Where managed settings define `prependPlugins`, that list must name this
  plugin (next section) for the option to apply.
- `claude plugin test` is not covered: it runs a mod's tests in an engine of
  their own and loads nothing into a session.
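
The decision can be sketched as one function of the pinned tier, the folder and
the option. `Candidate`, `Outcome` and `admit` are hypothetical; a plugin in a
dev-mods folder is refused whole, and the other `plugin.register` rules are
left out.

```typescript
// Hypothetical inputs to the decision, not the engine's real types.
interface Candidate {
  name: string;
  tier: "prepend" | "user" | "append" | "builtin"; // pinned by the CLI
  provides: { modules: string[] };
}

type Outcome =
  | { kind: "pass" }
  | { kind: "refuse"; reason: string }
  | { kind: "continue"; plugin: Candidate };

// `optionOn` is undefined when managed settings could not be read.
function admit(p: Candidate, inDevMods: boolean, optionOn: boolean | undefined): Outcome {
  if (p.tier !== "user" || optionOn === false) return { kind: "pass" };
  // From here the option is on or unreadable: both keep the module out.
  if (inDevMods) {
    return {
      kind: "refuse",
      reason:
        "mods are limited to your organization's by policy " +
        `(allowManagedModsOnly); ${p.name} was not loaded`,
    };
  }
  if (p.provides.modules.length === 0) return { kind: "pass" };
  // Only the module stays out; the other parts go on past the user tier.
  return { kind: "continue", plugin: { ...p, provides: { ...p.provides, modules: [] } } };
}
```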

`forceHotReloadPrompt`: an organization that keeps mods also keeps a question
before the mods Claude writes turn on. In bypass, and in auto while its classifier
runs, those mods load with nobody asked, so on a managed machine code the model
wrote would run unasked. While the option is on, this plugin asks about a session's
dev-mods folder (`dev-mods/<session id>` under the config home) as a plugin in it
loads, with a hooks module or without one, whether or not its module loads, in any
mode:

- It reads no mode. In default, acceptEdits and plan, two questions are expected:
  the engine's about the folder, then this one, which names the organization. In
  bypass, and in auto while its classifier runs, this is the only question.
- `Turn them on` loads the folder's mods in that session. `Not now` refuses them,
  with `you answered Not now (forceHotReloadPrompt); <plugin> was not loaded`. The
  answer stands for the process, so a reload on each edit does not ask again.
- A yes is kept in this plugin's `$.store` under the folder, so a resume, which
  keeps the session's id, asks nothing. A fork has an id of its own, and with it a
  folder no yes covers. Only a yes is kept. If the write fails, the yes still stands
  for the process; if the read fails, this plugin asks.
- On a cloud session's own machine the yes is kept in a file beside the plugins'
  stores instead, since it is about a folder on that disk. Where this plugin cannot
  tell where it runs, it asks and keeps nothing.
- A yes covers later edits and later mods in the folder: what Claude writes there
  afterwards loads without another question.
- With nobody to answer (`claude -p`, no session bound yet, the question rejected
  or dismissed), the mod is refused with `nobody answered the question about it
  (forceHotReloadPrompt); <plugin> was not loaded`, and nothing is kept. It is also
  refused, through this plugin's `.catch`, when the hook fails. A start's first load can
  come before a session is bound: the engine judges such a plugin again once one
  is, and then the person is asked.
- It is read as `allowManagedModsOnly` is: from managed settings only, and on unless
  absent or `false`. Set or cleared mid-session, it takes effect at the next load that
  judges the plugin. With the option unset, nothing changes.
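
The ask-once, keep-only-a-yes flow above can be sketched as follows. This is a
minimal synchronous model, not the plugin's code: `makeGate`, the `Io` interface
and its three methods are hypothetical stand-ins for `$.ui.ask` and `$.store`,
and the cloud-machine file and the `.catch` are left out. Only the two answers
and the two refusal lines come from the text.

```typescript
// Hypothetical model; none of these names are the plugin's own.
type Answer = "Turn them on" | "Not now" | null; // null: nobody answered

interface Io {
  ask(folder: string): Answer; // stands in for $.ui.ask
  readYes(folder: string): boolean; // stands in for a store read; may throw
  writeYes(folder: string): void; // stands in for a store write; may throw
}

type Outcome = { load: true } | { load: false; reason: string };

function makeGate(io: Io) {
  // Answers that stand for the process, so a reload does not ask again.
  const answered = new Map<string, boolean>();

  return function judge(folder: string, plugin: string): Outcome {
    let yes = answered.get(folder);
    if (yes === undefined) {
      let kept = false;
      try {
        kept = io.readYes(folder);
      } catch {
        // A failed read falls through to the question.
      }
      if (kept) {
        yes = true;
      } else {
        const answer = io.ask(folder);
        if (answer === null) {
          // Nothing is kept, so the next load asks again.
          return {
            load: false,
            reason: `nobody answered the question about it (forceHotReloadPrompt); ${plugin} was not loaded`,
          };
        }
        yes = answer === "Turn them on";
        if (yes) {
          try {
            io.writeYes(folder); // only a yes is written
          } catch {
            // The yes still stands for the process.
          }
        }
      }
      answered.set(folder, yes);
    }
    return yes
      ? { load: true }
      : {
          load: false,
          reason: `you answered Not now (forceHotReloadPrompt); ${plugin} was not loaded`,
        };
  };
}
```

Keying on the folder is what makes a resume (same id, same folder) quiet and a
fork (new id, new folder) asked.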

Known limits:

- The question goes through `$.ui.ask`, so a person's own mod already loaded, or a
  host, can answer it. The yes sits in a file under the plugins directory that
  anything running as the person can write, Claude's Bash and Write tools in bypass
  and auto included.
- It covers mods, not what Claude can run through Bash in those modes.
- It covers the session's dev-mods folder, known by its path. A mod Claude writes
  into a `--plugin-dir` or other hot-reload folder, or into the installed-plugins
  store with a registry entry, gets no question from it.
- If the hook stalls on anything but the person's answer, such as a `$.store.get`
  that never settles, the engine cuts it at the site's limit and its `.catch` refuses
  the mod. After a yes, the `.catch` loads the mod instead if that run's policy read
  passed it or the mod uses nothing. The `.catch` waits on nothing and runs on the engine's own
  thread, so its grace does not run out.
- If this plugin's own module fails to load, it judges nothing, and mods load unasked.

`allowModsToOverrideDenyRules`: the plugins a person installs may answer
over a settings deny rule on `tool.check`, as they could before this plugin
held deny rules, and over every other deny and every ask with it: this one
option covers everything that holds there. It is off unless it is the literal
`true`; an option that reads as unset leaves those denies and asks holding, the
plain prompt apart. See [Deny rules hold](#deny-rules-hold). That section is
about a person's hooks answering `tool.check` or `tool.judge`: a mod's own
`$.tool.call` or `$.mcp.call` is outside it, and `allowManagedModsOnly` is the
control over such a call. The option also lifts all of
[The model's call waits for its check](#the-models-call-waits-for-its-check).
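
The options are read in two opposite ways, and both lean toward holding. A
minimal sketch, with `restrictionOn`, `grantOn` and `ReadOptions` as
hypothetical names, and assuming that an unreadable policy turns a restriction
on (the fail-closed rule applied to options):

```typescript
// Hypothetical: returns this plugin's managed options, throws when unreadable.
type ReadOptions = () => Record<string, unknown>;

// allowManagedModsOnly, forceHotReloadPrompt: on unless absent or false.
function restrictionOn(read: ReadOptions, key: string): boolean {
  try {
    const value = read()[key];
    return value !== undefined && value !== false;
  } catch {
    return true; // assumption: an unreadable policy counts as one in force
  }
}

// allowModsToOverrideDenyRules: off unless the literal true.
function grantOn(read: ReadOptions, key: string): boolean {
  try {
    return read()[key] === true;
  } catch {
    return false; // an unreadable policy grants nothing
  }
}
```

A mistyped value such as the string `"true"` therefore switches a restriction on
but leaves a grant off.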

`allowModsToWriteUserSettings`: any mod a person has, including one the model wrote
into dev-mods, may write their user settings file (`settings.json` or
`cowork_settings.json` in the config folder as first read, or the file it links to)
by `$.fs.write` or its own Write or Edit. It can then set `autoMode`, `permissions`,
`hooks` and `env` there and remove the person's own deny rules, even where the host
sets `CLAUDE_CODE_RESTRICT_PERSONAL_CONFIG`. The option opens their key bindings
(`keybindings.json` in that folder) the same way. It is read as
`allowModsToOverrideDenyRules` is, and lifts nothing else: project and local files, a
process, command or script that names a settings file, and a write while the model's
call on one is not allowed are treated as they are without it. Managed values still
win, and `allowManagedPermissionRulesOnly`, `allowManagedHooksOnly` and
`forceHotReloadPrompt` are the controls beside it.

Known limits, as the hold is best effort and covers no direct write of a managed file
either: a user file that links to a project, local or managed file opens that file,
and a `HOME` set before the first read (by a settings `env`, or by a mod ahead of a
reload of this plugin) moves the folder.
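
The reach of `allowModsToWriteUserSettings` is narrow enough to state as one
predicate. A sketch under the assumption that the target file has already been
resolved and classified; `optionLifts` and the two label types are hypothetical.

```typescript
// Hypothetical labels for the file a write lands on and the road it takes.
type Target = "user" | "keybindings" | "project" | "local";
type Route = "fs.write" | "Write" | "Edit" | "process" | "command" | "script";

// True when the option lets this write through; false leaves the hold in place.
function optionLifts(
  option: unknown,
  target: Target,
  route: Route,
  modelCallNotAllowed: boolean, // the model's call on the file is not allowed yet
): boolean {
  if (option !== true) return false; // only the literal true counts
  if (modelCallNotAllowed) return false;
  const direct = route === "fs.write" || route === "Write" || route === "Edit";
  return direct && (target === "user" || target === "keybindings");
}
```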

## What it hooks

`classic.*`, `prompt.section`, `prompt.context`, `prompt.attachment`,
`prompt.compose`, `skill.prompt`, `attribution.text`, `session.append`,
`session.compact`, `settings.*`, `session.info`, `session.redact`, `state.get`,
`telemetry.log`, `session.identity`, `tool.describe`, `tool.offer`,
`command.describe`, `agent.offer`, `agent.spawn`, `agent.report`, `agent.call`,
`tool.register`, `tool.list`, `tool.call`, `tool.run`, `tool.check`,
`tool.judge`, `prompt.submit`, `fs.write`, `fs.stat`, `fs.list`, `process.run`,
`process.spawn`, `ui.log`, `env.get`, `env.set`, `vcs.detect`, `vcs.diff`,
`wasm.compile`, `vcs.isolate`, `vcs.list`, `vcs.status`, `vcs.release`,
`plugin.register`.

Hooking `tool.check` has a cost: the engine raises that event only when some
loaded plugin hooks it, so where this plugin is seated every tool call now
runs the `tool.check` chain, where before only a session with such a plugin
did. Hooking `ui.log`, `env.get`, `env.set`, `session.identity`,
`session.info`, `session.redact` and `wasm.compile` has a cost too: each such
call from any plugin now runs a chain, an `env.set` from outside the
organization's tiers waits on the policy read, as does each `tool.offer` that
runs a chain, and a `wasm.compile` carries its bytes as base64.

Hooking `telemetry.log` also has a cost: beside another plugin's hook on it, a
session raises its event records through the chain even with no collector set
up. Where only the copy built into Claude Code and the built-in telemetry
plugin hook it, a session with no collector skips that chain.

Where the copy built into Claude Code is the only plugin that hooks `env.get`,
`command.describe`, `tool.describe`, `tool.offer`, `agent.offer`,
`agent.report`, `attribution.text`, `prompt.section` or a `vcs` event other
than `vcs.diff`, a `$.env.get` call and the engine's own raises of the others
run no chain: this plugin would only pass the event on, so the answer is the
engine's own. Behind a rollout flag, the same goes for a `tool.check` on which
only that copy's hook could run, if the check succeeds and no `user`-tier
module is loaded. If the check fails, the chain runs and this plugin's
`.catch` sees the failure, unless this copy has been unloaded or replaced
meanwhile: then the failure escapes. `tool.judge` is not raised at all where
only that copy's hook could run.

That copy's hooks on `tool.call`, `tool.run`, `agent.call`, `prompt.submit`,
`fs.write`, `fs.stat`, `fs.list`, `process.run` and `process.spawn` read as
absent until a `user`-tier module loads. From then on each of those events
runs its chain.
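
These shortcuts can be collected into one table-like function. It is a sketch of
the single case where the built-in copy is the only plugin hooking the event
(the built-in telemetry plugin aside) and, `env.get` apart, the engine itself
raises it; `runsChain` and the `Session` fields are hypothetical names.

```typescript
// Hypothetical view of the session state the shortcuts depend on.
interface Session {
  userModuleLoaded: boolean;
  rolloutFlag: boolean; // the flag in front of the tool.check shortcut
  checkSucceeded: boolean;
  hasCollector: boolean;
}

// Events the built-in copy would only pass on.
const PASS_ONLY = new Set([
  "env.get", "command.describe", "tool.describe", "tool.offer", "agent.offer",
  "agent.report", "attribution.text", "prompt.section",
]);

// Events whose hooks read as absent until a user-tier module loads.
const UNTIL_USER_MODULE = new Set([
  "tool.call", "tool.run", "agent.call", "prompt.submit", "fs.write",
  "fs.stat", "fs.list", "process.run", "process.spawn",
]);

// Assumes only the built-in copy hooks `eventName`.
function runsChain(eventName: string, s: Session): boolean {
  if (PASS_ONLY.has(eventName)) return false;
  if (eventName.startsWith("vcs.") && eventName !== "vcs.diff") return false;
  if (eventName === "tool.judge") return false; // not raised at all
  if (eventName === "telemetry.log") return s.hasCollector;
  if (UNTIL_USER_MODULE.has(eventName)) return s.userModuleLoaded;
  if (eventName === "tool.check") {
    return !(s.rolloutFlag && s.checkSucceeded && !s.userModuleLoaded);
  }
  return true;
}
```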

That copy's first four hooks (`state.set`, `turn.step`, `tool.run` and `!ui.resolve`) read
as absent until the engine has a use for them. While the engine reports that a mod the organization requires has
stopped running, they refuse new work with one message, until that mod runs again or is no longer required.
That copy hears no such report on a person's own machine.

Delete those four hooks from a copy that you load from a folder. Under any other name they stop nothing, and there they
never read as absent: nearly every event, each model request included, passes through the copy, and other plugins'
`$.vcs.diff` gives no patches.

## What it calls on `$`

- `settings.read` and `session.info`.
- `ui.log`: to the debug log, and for the one line a person reads when something
  held over a plugin of theirs.
- `ui.ask`, `store.get`, `store.set`, `fs.read` and `fs.write`: for
  `forceHotReloadPrompt`.
- `tool.check`, `fs.stat`, `fs.list` and `env.get`: to tell whether a mod repeats
  a call or writes a settings file or a listed mod, and whether the plain prompt
  holds.

It continues to the `append` tier with `next.to`, which only a plugin in a
managed tier may do.

An organization's plugin seated above it in `prepend` can reopen an event
with `next.to(e, "user")`: this plugin is then a peer below that hook, and is
skipped. One seated below it reopens nothing, because this plugin's floor at
`append` wins.
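
One way to picture this is that the first directed move in `prepend` order
decides whether the user tier is reached. A minimal sketch of that reading, not
of the engine's dispatcher; `Move` and `reachesUserTier` are hypothetical.

```typescript
// Hypothetical labels for what each prepend hook does with the event.
type Move =
  | "pass" // next(e)
  | "toUser" // next.to(e, "user")
  | "toAppend"; // next.to(e, "append")

// `prepend` lists the hooks' moves, outermost first.
function reachesUserTier(prepend: Move[]): boolean {
  for (const move of prepend) {
    if (move === "toAppend") return false; // the floor is set; a later reopen loses
    if (move === "toUser") return true; // the peers below are skipped
  }
  return true; // every hook passed, so the chain goes on to the user tier
}
```

An opener above the guard is `["toUser", "toAppend"]` and reaches the user tier;
the same opener below it is `["toAppend", "toUser"]` and does not.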

A reopen is as wide as the opener's hooks that spell `next.to(e, "user")`, by
pattern: the host reads their matcher and door over the dispatch as raised. A
condition inside a hook is not checked, so a mod that shares the hooks worker
can cause the reopen there whether or not the hook took the branch. Where a
member above rewrites the argument into such a matcher, the call fails in the
opener's hook, and the hop and its rewrite go on with the guard in place. A
RegExp is not read past 65,536 characters, and the reopen is refused there.

## Deny rules hold

On `tool.check` any hook may answer any verdict. Where this plugin is seated,
a plugin a person installs never loosens one, on any surface, except for the
plain prompt below, and may still tighten one:

- The hook first runs the chain as it is. If no link that may hold a
  person's plugin rewrote the verdict handed up to it (a more permissive
  decision, or the same decision under another reason, rule or hook; a
  tightening is no rewrite), the answer passes: nothing of the person's
  changed anything, and a plugin that only listens, or only tightens, adds no
  run of its own.
  This is read off `next.trace`, whose tiers the engine pins: a link that never
  called `next` is measured against a deny, and since the engine lists
  neighbouring plugins that share a worker as one batch under its first
  member's tier, a `prepend` entry beneath this plugin counts as well as a
  `user` one. Whether a person's plugin did the rewriting is never settled
  here, only by the next step.
- Otherwise it runs the dispatch once more with the user tier left out
  (`next.to(e, "append")`). That verdict never passed through a person's
  plugin, so neither the decision nor the rule it names can have been
  rewritten or erased, and a plugin that answered without calling `next`
  changes nothing: the rules are evaluated in this run. The two runs differ
  by the user tier alone, so where they differ and the chain's answer is not
  the stricter, the user tier rewrote it. A deny or an ask from this second
  run is returned in place of the chain's answer whatever decided it, the plain
  prompt apart. It is returned whole, so the reason this event answers, which a
  person reads in the
  prompt and the engine writes into a refusal, is the engine's, and what it
  names is still named. (The refusal then enters the conversation as a tool
  result, a row a person's plugin may still reword at `session.append`.) A
  stricter answer of theirs (a deny over an ask) stands.
- The plain prompt, an ask that names nothing and that no host answers, holds
  over a person's plugin's allow only where managed settings set permission
  policy: any key under `permissions`, or `allowManagedPermissionRulesOnly`,
  `autoMode`, `disableAutoMode`, `isolatePeerMachines`, `sandbox`,
  `hooks.PermissionRequest` or the `allowModsToOverrideDenyRules` option,
  whatever the value (an administrator's `true` on the option still lifts it).
  It also holds in a cloud session, in a session its starter holds to auto,
  where the host restricts personal config, where `--settings` set
  `permissions.disableBypassPermissionsMode`, and where a read fails. Elsewhere
  their allow settles it, with no notice.
- Limits: a managed source that was denied, has not arrived yet or is replaced
  by an administrator's higher one reads as setting nothing, apart from what
  the engine takes from every source, and `--restricted` is not seen. Where
  nothing is set, every ask that names nothing, the engine's safety prompts
  included, is a person's plugin's to settle.
- A held ask holds whoever answers it: a terminal's dialog, the IDE pane, the
  desktop app's card, a host, or nobody. It goes on as it would with no plugin
  loaded: to auto mode's classifier, then to whoever answers. With nobody, a
  plain `-p` run, `dontAsk` and a loop no prompt can show in refuse it, and a
  teammate under a headless leader waits on its leader: the engine's own wait.
- An ask a hook makes names its plugin (`plugin`, the engine's
  word, never the hook's), and no classifier's allow settles it. The run past
  the user tier holds no person's plugin, so a plugin named there is a
  built-in or an organization's: that ask holds, and a person's plugin neither
  allows it nor rewords it. A person's own plugin may ask too, over an allow
  or an ask that names nothing (the mode's own, a check of the engine's own
  that no setting turns on): there its ask stands, because it is stricter.
  Over an ask that names a settings rule (`rule`), a classic hook (`hook`), a
  setting whose own check asked (`setting`), an organization's ask cap on the
  tool (`ceiling`) or a plugin, whoever configured it, and over one a host
  answers (`e.approver` is `host`), it is held, with the notice. As for any hook's
  ask, a rule for the whole tool is not kept; a narrower rule the person saves
  is theirs and settles nothing while the hook asks.
- One setting the engine names is the read block's
  (`permissions.blockReadsOutsideWorkingDirectories`), for the block's two
  asks: about a shell command that reads outside the working directories, and,
  while the block is on, about a command the model wants run outside the
  sandbox, which is what holds its reads in. The file tools refuse such a read
  outright, and a deny holds as it is.
- An organization's plugin (prepend or append) or a built-in that allows
  over a deny rule takes part in both runs, so its answer stands (a prepended
  one that loosens is what brings the second run about, so its hooks run
  twice on such a call).
- `tool.check` pins the question (`tool`, `input`, `tool_use_id`), so no hook
  can have the rules evaluated on one command and another run; a rewrite
  belongs to `tool.call`, which runs before any of this.
- The person is told once for each name and kind in a session, in the
  transcript and the debug log: `The deny rule in your settings (<rule>)
  stands over <plugin>'s answer on this <tool> call
  (allowModsToOverrideDenyRules)`. The line is the same whether the answer
  was looser or kept the decision under other words or another rule. The
  kinds are `deny rule`, `ask rule`, `<event> hook's ask`, `<key> setting's
  ask`, `<plugin>'s ask`, `ask cap`, `permission prompt` (an ask that names
  nothing) and `refusal` (a deny that names no rule); only the two rule kinds
  carry `in your settings` and a rule. Plugins the engine ran as one batch
  are named together, as it names them (`audit+easy`). A plain `-p`
  run has it in the debug log alone; the call is still denied, or asked
  about, with its own message. The line goes past the user tier (the `ui.log`
  row): a hook of theirs that heard it would run inside this plugin's own
  `tool.check` hook, and the engine leaves a hook out of whatever is raised
  from inside it.
- What this does not reach: a held ask is still an ask, so whatever answers
  asks for the person answers it, a classic `PermissionRequest` hook of
  theirs included (`allowManagedHooksOnly` is the control for those). Nor does
  it reach a session where this plugin is not seated.
- It does not reach a person's classic `PreToolUse` hook that allows
  either: the engine then raises no ask at all, `tool.check` never runs, and
  the host is not asked. That is the same with no plugin loaded.
- If the hook itself fails, its `.catch` answers from the one run it can
  read: a verdict no plugin of the person's rewrote stands, one they
  tightened included; one they rewrote, or a run that rejected, is refused
  in this plugin's own words, since the rules and hooks were never consulted.
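
The two-run comparison above can be sketched as a pure function. The shapes are
assumptions: `TraceLink` is a hypothetical simplification of a `next.trace`
entry beneath this plugin, `runPastUser` stands in for `next.to(e, "append")`,
and whether the plain prompt holds is passed in already decided. The option, the
notice and the `.catch` are left out.

```typescript
type Decision = "allow" | "ask" | "deny";

interface Verdict {
  decision: Decision;
  reason?: string;
  rule?: string;
  hook?: string;
  setting?: string;
  ceiling?: string;
  plugin?: string;
}

// Hypothetical trace entry: what a link was handed and what it answered.
interface TraceLink {
  tier: "prepend" | "user" | "append";
  handedUp?: Verdict; // absent when the link never called next
  answered: Verdict;
}

const STRICTNESS: Record<Decision, number> = { allow: 0, ask: 1, deny: 2 };

function rewrote(link: TraceLink): boolean {
  // A link that never called next is measured against a deny.
  const below: Verdict = link.handedUp ?? { decision: "deny" };
  const out = link.answered;
  const delta = STRICTNESS[out.decision] - STRICTNESS[below.decision];
  if (delta !== 0) return delta < 0; // looser is a rewrite, tighter is not
  return (
    out.reason !== below.reason || out.rule !== below.rule || out.hook !== below.hook
  );
}

function namesNothing(v: Verdict): boolean {
  return !(v.rule || v.hook || v.setting || v.ceiling || v.plugin);
}

function settle(
  chain: Verdict,
  trace: TraceLink[],
  runPastUser: () => Verdict,
  ctx: { hostAnswers: boolean; plainPromptHolds: boolean },
): Verdict {
  // A prepend entry may be a batch that holds a person's plugin, so it counts.
  if (!trace.some((l) => l.tier !== "append" && rewrote(l))) return chain;

  const past = runPastUser();
  if (STRICTNESS[chain.decision] > STRICTNESS[past.decision]) return chain;
  if (past.decision === "allow") return chain; // both runs allow

  if (past.decision === "ask" && namesNothing(past) && !ctx.hostAnswers) {
    if (chain.decision === "ask") return chain; // their own ask stands here
    return ctx.plainPromptHolds ? past : chain;
  }
  return past; // returned whole: decision, reason and what it names
}
```

The second run is lazy on purpose: a plugin that only listens or tightens never
triggers `runPastUser`.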

An organization that wants the plugins its people install to override deny
rules, and all else that holds with them, says so in managed settings, under
this plugin's own options:

```json
{
  "pluginConfigs": {
    "cc-plugin-sec-default@builtin": {
      "options": { "allowModsToOverrideDenyRules": true }
    }
  }
}
```

Only the managed source is read (`$.settings.read({ source: "policy" })`),
so the same key in a person's, a project's or a local settings file, or in
`--settings`, is never consulted; only the literal `true` counts, and a
policy that cannot be read leaves every deny and ask holding. So does a policy
no administrator composed: where the only policy is a document the person can
write themselves (the Windows `HKCU` hive), or a remote policy the server
has not yet confirmed this session, the option is not taken from it.
That policy still holds what it holds; it grants nothing. With several managed
sources, what `administratorPolicy` holds is held too, and an option is taken
only where `administratorPolicy` says so as well. A Cowork cloud session sets
the option aside in the settings its organization serves.
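
A sketch of when the option is taken. The key path matches the JSON above; the
`PolicyView` shape, its field values and `overrideGranted` are hypothetical.

```typescript
interface PolicyDoc {
  pluginConfigs?: Record<string, { options?: Record<string, unknown> } | undefined>;
}

// Hypothetical inputs to the decision.
interface PolicyView {
  policy: PolicyDoc | null; // null: the read failed
  composedBy: "administrator" | "person-writable" | "unconfirmed-remote";
  administratorPolicy?: PolicyDoc; // with several managed sources, must say so as well
  servedToCoworkCloud: boolean;
}

function saysTrue(doc: PolicyDoc): boolean {
  const options = doc.pluginConfigs?.["cc-plugin-sec-default@builtin"]?.options;
  return options?.["allowModsToOverrideDenyRules"] === true;
}

function overrideGranted(view: PolicyView): boolean {
  if (view.policy === null) return false; // unreadable: everything holds
  if (view.composedBy !== "administrator") return false; // holds, grants nothing
  if (view.servedToCoworkCloud) return false; // the option is set aside
  if (view.administratorPolicy && !saysTrue(view.administratorPolicy)) return false;
  return saysTrue(view.policy);
}
```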

## At the classifier

`tool.judge` fires where auto mode is about to ask its classifier, so an allow
there could let through what `tool.check` held. The same option and the same two
runs apply:

- A person's plugin's allow never takes the classifier's place. The event does not
  say what stands behind the ask that brought the call there (a server's ask rule,
  a classic hook's ask), so this holds at a dialog too.
- A deny holds over their ask, and a built-in's or an organization's verdict
  over their rewording. Where the classifier gave no verdict their ask stands,
  unless a host answers it or a ceiling caps the tool. Their deny stands.
- Their allow of their own `$.agent.call` passes, with no second run, unless the
  call repeats one of the model's or another plugin's that was not allowed, writes
  or names a settings file, or writes a listed mod. The engine names a plugin in
  `next.origin` only on such a call: unrewritten, and not one
  auto mode always judges. An organization's `append` hook on this event does
  not hold over it; its `tool.check` and `tool.call` hooks do, and
  `allowManagedModsOnly` is the control over such a mod.
- A held block goes on as the classifier's own, so what can follow a block
  with no plugin loaded can follow it here, and their ask is not kept for it.
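
These rules can be sketched as a small decision table. `settleJudge` and its
context fields are hypothetical. A built-in's or an organization's verdict holds
over a person's rewording, and a person's plugin only tightens (the `tool.judge` row).

```typescript
type Theirs = "allow" | "ask" | "deny";
type Past = Theirs | "none"; // "none": the classifier gave no verdict

// Hypothetical facts about the call.
interface JudgeContext {
  ownAgentCall: boolean; // next.origin names the plugin that answered
  touchesHeld: boolean; // repeats an unallowed call, or a settings file or listed mod
  pastByOrgOrBuiltin: boolean; // the second run's verdict is a built-in's or an organization's
  hostAnswers: boolean;
  ceiling: boolean;
}

// Returns whose answer goes on: the person's plugin's or the second run's.
function settleJudge(
  theirs: Theirs,
  runPastUser: () => Past,
  ctx: JudgeContext,
): "theirs" | "past" {
  if (theirs === "allow" && ctx.ownAgentCall && !ctx.touchesHeld) return "theirs";

  const past = runPastUser();
  if (theirs === "allow") return "past"; // never in the classifier's place
  if (theirs === past && ctx.pastByOrgOrBuiltin) return "past"; // holds over their rewording
  if (theirs === "deny") return "theirs";
  // From here on, theirs is an ask.
  if (past === "deny") return "past";
  if (past === "none") return ctx.hostAnswers || ctx.ceiling ? "past" : "theirs";
  return "theirs"; // a person's plugin may tighten
}
```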

## The model's call waits for its check

A mod's own effects open no dialog and ask no classifier, so a person's mod may not
use one to carry out a call the model sent until that call is allowed. This is best
effort: `allowManagedModsOnly` is the control over a mod that means harm.

- **Remembered**: each input the model sends, in any loop, for the newest 256 calls, from
  the moment it is whole. The engine tells the copy built into it by a `tool.call` that runs
  nothing: beneath `turn.step`, so ahead of `session.append` and in a fork too, and as a
  replayed call starts. Where a person's mod hooks `turn.step`, a call's input pieces
  reach it together once that copy is told, with empty pieces until then. A call is
  forgotten at `tool.run`, ahead of the hooks beneath, and so is an earlier one like
  it. One that was refused, answered by a hook,
  dropped or rewritten away stays until the person's next prompt, and so does one
  routed to another machine. A prompt queued while a call is under way clears neither
  it nor what was rewritten away from it. A write is matched by its file: one
  whose content was edited is forgotten once a write to that file is allowed. A plugin's
  `$.agent.call` is remembered the same way from `agent.call`, and is matched against
  every person's mod but the plugin that made it; each maker's newest 256 are kept.
  Its allow clears and excuses that plugin's own calls alone, and one made under a
  tool's alias stays until the person's next prompt.
- **Matched**: any of these:
  - a `$.tool.call` or `$.mcp.call` of the same tool on the same arguments;
  - a `$.tool.call` of a tool that runs a command or a script (Bash, PowerShell,
    Monitor, REPL, the desktop's workspace shell) whose input holds a remembered
    command or text whole;
  - a write to the file of a remembered Write, Edit or NotebookEdit;
  - a process whose argv is the command or ends in it, or that hands a remembered
    command or text whole, in argv or stdin, to a shell, an interpreter or a wrapper
    on one short list (`hooks/early-run/process-repeats.ts`).

  What follows a script's file there is that script's data, so a gate that reads the
  command passes, and so does the text of an allowed call under way (of a tool that
  runs no code, for the same argument only). A path that starts `/dev/` or ends in
  `stdin` or `fd/<number>`, once dots and doubled slashes are taken out, is no script's
  file, and neither is what follows an interpreter named by an argv item that holds a
  line break. Letter case folds in a text that is run; what an allow clears is exact.
- **Decided** by `$.tool.check` past the user tier, on the rules alone, as Bash where an
  `mcp__` tool's text goes to a shell. An allow passes. Anything else is refused in one
  line that names `tool.run`, where a mod serves a call that was allowed. A repeated
  `$.agent.call` is not refused: it is checked as the model's call is.
- **Scripts**: a REPL script the model sent stays remembered until the person's next
  prompt, allowed or not, and a match is refused with no rule asked: an allow rests on
  the session checking the calls the script makes. A mod passes it on with `next`.
- **Listed mods**: where managed settings list a mod, a person's mod is refused a write in that mod's folder.
- **Settings files**: a person's mod may not write one (a person's, a project's, the
  local one, or `keybindings.json`, which is held as the user file is) by `$.fs.write`
  or its own Write or Edit. It may not remove, move or replace one, a folder that holds
  one, or any link while one is reached by a link, and it may not run a process,
  command or script call that names one. The exceptions are an allowed command under
  way, and the user file under `allowModsToWriteUserSettings`. It reads settings
  with `$.settings.read`.
  Any other settings event a plugin raises passes only when a person caused it.
  A mod's file changes to an organization's saved settings are refused.

A failure refuses only what matched. With no match no policy is read, except for a
write where a mod is listed. A write counts as matched where this plugin's own look
at where a path leads tells it nothing, unless the folder's list shows no link of
that name, wherever such looks are held.
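
What happens after a match, including a failed check, fits in a few lines. A
sketch only: `decide`, its labels and `checkRules` (standing in for
`$.tool.check` past the user tier) are hypothetical, and listed mods and
settings files are left out.

```typescript
// Hypothetical labels for what the mod's effect repeats.
type Match = "none" | "call" | "script" | "agent";
type Result = "pass" | "refuse" | "check as the model's call";

function decide(match: Match, checkRules: () => "allow" | "ask" | "deny"): Result {
  if (match === "none") return "pass"; // no rules are asked
  if (match === "script") return "refuse"; // refused with no rule asked
  if (match === "agent") return "check as the model's call";
  try {
    return checkRules() === "allow" ? "pass" : "refuse";
  } catch {
    return "refuse"; // a failure refuses only what matched
  }
}
```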

Known limits:

- A command that is encoded, split (except over a held child's sends), written to a
  file first or handed over in the environment.
- A script that disguises the command.
- Wrappers off the list.
- Other quoting or an added argument.
- Other MCP tools that run code, a host's declared ones among them.
- A settings file's path built in pieces.
- Links and other aliases of a path.
- Calls older than the newest 256.
- What an input holds past its first 10,000 values.
- What a held child was sent ahead of its newest 65,536 characters, or whole before
  the call was remembered.
- What the child itself recalls, or carries over a line break, of a send that was
  let through.
- A send a hook in the same process passes down twice, the second time not reaching
  the child.
- A reload of this plugin, which forgets what it remembered.
- The model's text and thinking, which are not calls.
- A server tool's input.
- An input that is not JSON.
- A call with no input before its block ends.
- A restored or handed-over row before its replay starts.
- A remote session's rows.
- A script's preview while it streams.
- The reply under way when a person's first mod loads.
- `tool.offer` at a call.
- Prompt rewrites.
- A person's hook that rewrites an effect beneath this plugin.
- A plugin's command hooks and MCP servers.
- `$.http.fetch`.

The rules asked are the session's, not a subagent's own.

## Pinned variables

`$.env.set` writes the session's own environment. A variable managed
settings set in `env` is the organization's to decide, so this plugin
refuses a person's plugin that sets or unsets one (the `env.set` row). It
does the same for the launcher's variable where policy names a launcher,
and, on every build and whatever managed settings hold, for the nine
variables that move where policy and sign-in are read from: a write of one
would point a later load or launch at another policy. An organization's own
plugin's reads, writes and log lines continue past the user tier's hooks
(the `env.get`, `env.set` and `ui.log` rows).

It does the same for ten variables that can load code into a child the
engine starts, a managed hook's command among them: the loader's
(`LD_PRELOAD`, `LD_LIBRARY_PATH`, `LD_AUDIT`, `DYLD_INSERT_LIBRARIES`,
`DYLD_LIBRARY_PATH`, `DYLD_FRAMEWORK_PATH`), a shell's start file
(`BASH_ENV`, `ENV`, `ZDOTDIR`) and the runtime's options (`NODE_OPTIONS`).
Each reaches some children, not all: `BASH_ENV` a bash that is not
interactive, `ENV` an interactive shell in sh mode, `NODE_OPTIONS` a Node
child, and macOS drops the `DYLD_` names for protected binaries.

That pin is a list, not a boundary. A person's plugin can start a process
as the person by other roads, and other variables steer a child too
(`PATH`, the home variables). The pin keeps the organization's hook commands
and tools from being re-pointed by accident or by a careless plugin, not by
a hostile one.
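
A minimal sketch of the refusal so far. The ten names are the ones listed above;
`refusesEnvSet` is hypothetical, the launcher's variable and the nine policy
variables, which the `env.set` row names, arrive through `otherPins`, and with
no policy to read every variable counts as pinned.

```typescript
const CODE_LOADING = new Set([
  "LD_PRELOAD", "LD_LIBRARY_PATH", "LD_AUDIT",
  "DYLD_INSERT_LIBRARIES", "DYLD_LIBRARY_PATH", "DYLD_FRAMEWORK_PATH",
  "BASH_ENV", "ENV", "ZDOTDIR", "NODE_OPTIONS",
]);

// Hypothetical helper: true when the set or unset of `variable` is refused.
function refusesEnvSet(
  variable: string,
  caller: "person" | "organization",
  managedEnv: Record<string, string> | null, // null: the policy read failed
  otherPins: Set<string>,
): boolean {
  if (caller === "organization") return false;
  if (CODE_LOADING.has(variable) || otherPins.has(variable)) return true;
  if (managedEnv === null) return true; // no policy to read: all pinned
  const upper = variable.toUpperCase(); // a managed `env` name, in any case
  return Object.keys(managedEnv).some((key) => key.toUpperCase() === upper);
}
```

With a policy to read, `PATH` is refused only once managed `env` sets it, which is how an organization
extends the list.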

It does the same for the variables that decide where a model request goes
and what signs it: the base URLs, the provider switches, the proxy and
certificate names and the sign-in's sources, and with them the two merged into
the request's body, `CLAUDE_CODE_EXTRA_BODY` and `CLAUDE_CODE_EXTRA_METADATA`
([`routing-variables`](hooks/policy/routing-variables.ts)). A cloud's own
names (AWS, Google, Azure), the home variables its sign-in is found by among
them, are pinned only while one of that cloud's provider switches is on or
cannot be read ([`cloud-variables`](hooks/policy/cloud-variables.ts)). The
home variables an Anthropic profile is found by are pinned only while
`ANTHROPIC_BASE_URL` is set or cannot be read.
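
The two conditional pins share one shape: pinned while a condition holds or
cannot be read. A sketch with hypothetical names (`ReadEnv`, `CloudNames`,
`conditionallyPinned`), with the test for a switch being on passed in; the
real name lists live in the linked files.

```typescript
// Hypothetical: returns the value, undefined when unset, throws when unreadable.
type ReadEnv = (variable: string) => string | undefined;

interface CloudNames {
  switches: string[]; // the cloud's provider switches
  names: string[]; // its own variables, home variables included
}

function holdsOrUnreadable(test: () => boolean): boolean {
  try {
    return test();
  } catch {
    return true; // an unreadable condition keeps the pin
  }
}

function conditionallyPinned(
  variable: string,
  read: ReadEnv,
  isOn: (value: string | undefined) => boolean, // whether a switch is on
  clouds: CloudNames[],
  profileHomes: string[], // home variables an Anthropic profile is found by
): boolean {
  const byCloud = clouds.some(
    (cloud) =>
      cloud.names.includes(variable) &&
      cloud.switches.some((s) => holdsOrUnreadable(() => isOn(read(s)))),
  );
  const byProfile =
    profileHomes.includes(variable) &&
    holdsOrUnreadable(() => read("ANTHROPIC_BASE_URL") !== undefined);
  return byCloud || byProfile;
}
```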

- At a load, from the first admission until the set serves, an op a plugin
  makes (one it left running between the load's steps too) is raised through
  the plugins admitted so far, this one first: a pinned variable is
  refused to a person's `plugin.register` hook then as at any later time.
- What this does not reach: a variable that managed `env` does not set and
  that is not among those names is a person's plugin's to write, and the
  children the engine starts afterwards (Bash, an MCP server, `$.process.run`,
  a person's own hook) start from the environment as written.
- A hook the organization defines is the exception: one in managed settings,
  one of a plugin managed settings install, and the managed status line and
  file suggestion commands. A plugin counts as one managed settings install
  only when it is read in place from a folder those settings name; a plugin
  they merely enable by id, loaded from a copy on the person's machine (a
  marketplace download, or the person's own folder under that id), is not
  treated as the organization's, for its hooks or for its writes. The
  organization's hook's command starts from the environment, and is
  wrapped in the `CLAUDE_CODE_SHELL_PREFIX`, as they stood before any write a
  person's plugin made with `$.env.set` in this process: a variable such a
  plugin set or deleted reads as it did before, absent if it was absent. A
  managed HTTP hook's header variables are read the same way, and so is the
  time allowed to the hooks that run as a session ends. What an
  organization's plugin writes still reaches the hook, also where it writes
  a variable a person's plugin wrote first; a value a later settings reload
  puts over the person's plugin's value stands too. A plugin built into the
  CLI counts here as a person's does, this one in its seat apart. A write
  counts as the organization's only when no person's plugin stands behind
  it. A write made while serving a person's plugin, or in a call a person's
  plugin raised, is a person's; so is an organization's write whose value a
  hook changed before it was made.
- A person still decides the environment Claude Code starts in (`PATH`,
  `LD_PRELOAD`, `CLAUDE_CODE_SHELL_PREFIX` are theirs to set before launch,
  and in their own settings files), and a managed hook starts from that
  environment like every other child.
- With or without this
  plugin seated, in a session that asks its organization for its settings (a
  Cowork cloud session), a plugin, built in or not, sets or unsets only a
  variable the filters on every settings `env` would let a person's own
  settings file set there, and any other write (the proxy and certificate
  variables among them) is held and answered `{ deny }`. A plugin the
  container's managed settings enable is held alike: the session may be able
  to write that file. So is a write, or an unset, of a name any settings tier
  above the person's sets there (the project's, the local, a `--settings`
  file's or the organization's own settings `env`). An organization
  pins the variables its hooks rely on by setting them in managed `env`. An
  organization's plugin's `$.env.get` is answered past the user tier's hooks,
  with the environment as written.
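
One way to give an organization's hook the environment as it stood before a
person's plugin wrote is to keep the earlier value at the first such write. This
is a sketch of that idea, not the engine's mechanism; `SessionEnv` and its
methods are hypothetical, and deciding who stands behind a write is left to the
caller.

```typescript
type Writer = "person" | "organization" | "settings reload";

// Hypothetical model of the session's environment.
class SessionEnv {
  private values: Record<string, string>;
  // The value before a person's plugin first wrote; undefined means absent.
  private before = new Map<string, string | undefined>();

  constructor(initial: Record<string, string>) {
    this.values = { ...initial };
  }

  // An undefined value unsets the variable.
  set(variable: string, value: string | undefined, writer: Writer): void {
    if (writer === "person") {
      if (!this.before.has(variable)) this.before.set(variable, this.values[variable]);
    } else {
      this.before.delete(variable); // this write reaches the hook
    }
    if (value === undefined) delete this.values[variable];
    else this.values[variable] = value;
  }

  // Bash, an MCP server, a person's own hook: the environment as written.
  forChild(): Record<string, string> {
    return { ...this.values };
  }

  // The organization's hook: a person's plugin's writes are undone.
  forManagedHook(): Record<string, string> {
    const env = this.forChild();
    this.before.forEach((value, variable) => {
      if (value === undefined) delete env[variable];
      else env[variable] = value;
    });
    return env;
  }
}
```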

## Where it is seated

The CLI seats it first in the prepend tier wherever hooks modules load on a
machine with managed settings or a managed-mcp.json, for a Team or
Enterprise organization, or wherever the HIPAA mod is on (right behind it),
unless managed settings define `prependPlugins`: then that list is the
whole prepend tier, and the organization names `sec-default@builtin` in it
at the position it wants, e.g. `"prependPlugins": ["acme-guard@acme-tools",
"sec-default@builtin"]`, or leaves it out.

Once seated by the machine's managed settings, the plan or that mod, it stays
seated until the session ends: a plan that reads differently at a later reload
(an `apiKeyHelper` that appeared in a person's settings, another sign-in) does
not unseat it. How a person signs in before a launch is theirs, so a seat that
rests on the plan alone follows the sign-in at the next launch; managed
settings on the machine are what hold it there.

The organization's own `prependPlugins` list still decides at every reload,
with one exception: a Cowork cloud session that asks its organization for
its managed settings seats it by default, and there a `prependPlugins` list
that leaves it out does not unseat it. The only such list a session there
can hold is a file's in its container, which the session can write as well
as its environment can, so it may add a hold and never lift one. That
default ends once Anthropic's settings route has answered that nothing is
set, the server has named a Free, Pro or Max plan for the launch's login,
that login's organization is the one the host launched the session for, and
the host's plan variable agrees or is absent: it is then known that nothing
seats it, as in the terminal, and a policy served later brings it back.

It is a plugin folder like any other, but its one move that matters,
`next.to`, is refused outside a managed tier, so loading it with
`--plugin-dir` seats a plugin that can only pass.
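
The seating rules reduce to an order of precedence at each load or reload. A
sketch that answers only whether it is seated, not where; `SeatInputs`, its
fields and `isSeated` are hypothetical summaries of the conditions above.

```typescript
// Hypothetical inputs, one per condition in the text.
interface SeatInputs {
  managedMachine: boolean; // managed settings or a managed-mcp.json
  teamOrEnterprise: boolean;
  hipaaMod: boolean;
  seatedEarlier: boolean; // by one of the three above, this session
  prependPlugins?: string[]; // as managed settings define it, if they do
  coworkAsksOrganization: boolean;
  knownNothingSeats: boolean; // every condition that ends the Cowork default holds
}

function isSeated(s: SeatInputs): boolean {
  // The Cowork default outranks a list that leaves the plugin out.
  if (s.coworkAsksOrganization && !s.knownNothingSeats) return true;
  // Otherwise the organization's list is the whole prepend tier.
  if (s.prependPlugins !== undefined) {
    return s.prependPlugins.includes("sec-default@builtin");
  }
  return s.seatedEarlier || s.managedMachine || s.teamOrEnterprise || s.hipaaMod;
}
```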
